---
allowed-tools: Read,Glob,Grep,Edit
description: Add a new notebook to registry.yaml
---

Add a new entry to `registry.yaml` for the notebook specified in the prompt above.

## Instructions

1. **Read the notebook** at the specified path to understand its content
2. **Check that the author exists** in `authors.yaml`:
   - Ask the user for the notebook author's GitHub username
   - Read `authors.yaml` and check whether that username exists as a key
   - If the author does NOT exist, ask the user for their details and draft an `authors.yaml` entry (write it only after the user approves it):
     - **name**: Full display name
     - **website**: GitHub profile URL or personal website
     - **avatar**: Use `https://github.com/<username>.png` as default
3. **Generate the registry entry** with these fields:

### Required Fields
- **title**: Use the notebook's first heading, or write a concise, descriptive title
- **description**: Summarize what the notebook teaches in 1-2 sentences
- **path**: The notebook path relative to the repository root
- **authors**: Use the GitHub username from step 2
- **date**: Use today's date in YYYY-MM-DD format, wrapped in single quotes as in the example entry
- **categories**: Select 1-2 appropriate categories from this list:
  - Agent Patterns
  - Claude Agent SDK
  - Cybersecurity
  - Evals
  - Fine-Tuning
  - Multimodal
  - Integrations
  - Observability
  - RAG & Retrieval
  - Responses
  - Skills
  - Thinking
  - Tools
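
The field rules above can be sketched in Python as a reference for the intended logic, not as something this command runs. The sketch assumes the notebook is a standard `.ipynb` JSON file with a top-level `cells` list. The helper names (`first_heading`, `build_entry`) and their parameters are hypothetical.

```python
import json
import re
from datetime import date
from pathlib import Path

CATEGORIES = {
    "Agent Patterns", "Claude Agent SDK", "Cybersecurity", "Evals",
    "Fine-Tuning", "Multimodal", "Integrations", "Observability",
    "RAG & Retrieval", "Responses", "Skills", "Thinking", "Tools",
}


def first_heading(notebook_path):
    """Hypothetical helper: return the first markdown heading, or None."""
    notebook = json.loads(Path(notebook_path).read_text(encoding="utf-8"))
    for cell in notebook.get("cells", []):
        if cell.get("cell_type") != "markdown":
            continue
        # "source" may be a list of lines or a single string; join handles both.
        for line in "".join(cell.get("source", [])).splitlines():
            # Assumption: '#'-style headings, with no '#' lines inside code fences.
            match = re.match(r"#{1,6}\s+(.+)", line)
            if match:
                return match.group(1).strip()
    return None


def build_entry(notebook_path, repo_root, description, username, categories,
                fallback_title):
    """Hypothetical helper: assemble the six required fields as a dict."""
    if not 1 <= len(categories) <= 2 or not set(categories) <= CATEGORIES:
        raise ValueError("pick 1-2 categories from the allowed list")
    # The registry stores paths relative to the repository root.
    relative = Path(notebook_path).resolve().relative_to(Path(repo_root).resolve())
    return {
        "title": first_heading(notebook_path) or fallback_title,
        "description": description,
        "path": relative.as_posix(),
        "authors": [username],
        "date": date.today().isoformat(),  # YYYY-MM-DD
        "categories": list(categories),
    }
```

Here `fallback_title` stands in for the hand-written title used when the notebook has no heading.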

### Style Guidelines
- Keep the title concise but descriptive (see existing entries for examples)
- Keep the description to about 15-20 words, focused on what the user will learn or build
- Choose categories that best match the notebook's primary focus
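
The length guideline is the one style rule that is easy to check mechanically. A minimal sketch, assuming words are whitespace-separated tokens; the `length_warning` name is hypothetical, and it returns a warning rather than raising because 15-20 words is an approximate target.

```python
def length_warning(description, low=15, high=20):
    """Hypothetical helper: return a warning string, or None if in range."""
    count = len(description.split())  # Assumption: whitespace-separated words.
    if count < low:
        return f"description has {count} words; aim for at least {low}"
    if count > high:
        return f"description has {count} words; aim for at most {high}"
    return None
```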

## Output

1. If the author is new, show the user the proposed `authors.yaml` entry for review and add it after approval
2. Show the user the proposed `registry.yaml` entry for review
3. After the user approves, use the Edit tool to add the entry to `registry.yaml`
4. Insert the entry in alphabetical order by path; if the file's ordering is unclear, append it to the end
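
One possible reading of the placement rule in step 4 is sketched here. It assumes "unclear" means the existing paths are not already sorted, and that plain case-sensitive string order counts as alphabetical. The `insertion_index` name and the sample paths are hypothetical.

```python
from bisect import bisect_right


def insertion_index(paths, new_path):
    """Hypothetical helper: position at which the new entry should go."""
    # Assumption: an unsorted file means the ordering is unclear, so append.
    if paths != sorted(paths):
        return len(paths)
    # Sorted file: binary search for the slot that keeps it sorted.
    return bisect_right(paths, new_path)


# Hypothetical paths, for illustration only.
print(insertion_index(["evals/a.ipynb", "tools/z.ipynb"], "skills/b.ipynb"))  # 1
print(insertion_index(["tools/z.ipynb", "evals/a.ipynb"], "skills/b.ipynb"))  # 2
```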

## Example Entry Formats

### authors.yaml (only if the author is new)
```yaml
github-username:
  name: Full Name
  website: https://github.com/github-username
  avatar: https://github.com/github-username.png
```
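
The author lookup from step 2 and the entry format above can be sketched together. This minimal version uses a text match instead of a YAML parser, so it assumes usernames are unquoted, unindented keys and that names need no YAML quoting. The helper names (`author_exists`, `author_entry`) are hypothetical, and defaulting `website` to the GitHub profile URL is an assumption.

```python
import re


def author_exists(authors_yaml, username):
    """Hypothetical helper: True if username is a top-level key."""
    # Assumption: keys are unquoted and start in column 0, so nested
    # fields such as "  name:" never match.
    pattern = rf"^{re.escape(username)}:"
    return re.search(pattern, authors_yaml, flags=re.MULTILINE) is not None


def author_entry(username, name, website=None):
    """Hypothetical helper: render a new authors.yaml entry for review."""
    # Assumption: fall back to the GitHub profile when no website is given.
    website = website or f"https://github.com/{username}"
    return (
        f"{username}:\n"
        f"  name: {name}\n"
        f"  website: {website}\n"
        f"  avatar: https://github.com/{username}.png\n"
    )
```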

### registry.yaml
```yaml
- title: Example Notebook Title
  description: Brief description of what this notebook covers and teaches users.
  path: category/notebook_name.ipynb
  authors:
  - github-username
  date: 'YYYY-MM-DD'
  categories:
  - Category Name
```
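
Unquoted values like those above break when a title or description contains `: `, which YAML reads as a mapping separator. A minimal rendering sketch that guards against this follows; the helper names (`scalar`, `render_entry`) and the conservative quoting rule are assumptions, not this repository's tooling. It relies on JSON string syntax being valid as a double-quoted YAML scalar.

```python
import json
import re

# Words some YAML parsers would read as booleans or null when unquoted.
RESERVED = {"true", "false", "yes", "no", "on", "off", "null", "y", "n"}


def scalar(text):
    """Hypothetical helper: quote text unless it is clearly safe unquoted."""
    # Assumption: a leading letter plus this character set needs no quotes.
    safe = re.fullmatch(r"[A-Za-z][\w ./,&()-]*", text)
    if safe and text.lower() not in RESERVED:
        return text
    return json.dumps(text, ensure_ascii=False)


def render_entry(entry):
    """Hypothetical helper: format a dict like the example entry."""
    lines = [
        f"- title: {scalar(entry['title'])}",
        f"  description: {scalar(entry['description'])}",
        f"  path: {scalar(entry['path'])}",
        "  authors:",
        *(f"  - {scalar(author)}" for author in entry["authors"]),
        # Single quotes keep the date a string rather than a parsed date.
        f"  date: '{entry['date']}'",
        "  categories:",
        *(f"  - {scalar(category)}" for category in entry["categories"]),
    ]
    return "\n".join(lines) + "\n"
```

With this rule, `RAG & Retrieval` stays unquoted, while a hypothetical title such as `Tools: A Primer` is emitted in double quotes.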
