---
allowed-tools: Bash(gh pr comment:*),Bash(gh pr diff:*),Bash(gh pr view:*)
description: Review links in changed files for quality and security issues
---

**IMPORTANT**: Only review the files explicitly listed in the prompt above. Do not search for or review additional files.

Review the links in the specified changed files against the following checks:

## Link Quality Checks
1. **Broken Links**: Identify links that are malformed or likely to be broken
2. **Outdated Links**: Flag links to deprecated resources or old documentation
3. **Security**: Ensure that no links point to suspicious or potentially harmful sites
4. **Best Practices**:
   - Links should use HTTPS where possible
   - Internal links should use relative paths
   - External links should point to stable, reputable sources
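
The purely syntactic parts of these checks can be sketched as follows. This is a minimal illustration of the logic, not a tool this command runs: the helpers `extract_links` and `check_link`, the set of accepted schemes, and the issue messages are all assumptions. It covers only inline Markdown links without titles and makes no network requests.

```python
import re
from urllib.parse import urlparse

# Matches inline links such as [text](target). Reference-style links,
# links with titles, and targets containing ")" are not handled.
INLINE_LINK = re.compile(r"\[[^\]]*\]\(([^)\s]*)\)")

# Assumption: schemes treated as acceptable ("" means a path or anchor).
ALLOWED_SCHEMES = {"", "http", "https", "mailto"}


def extract_links(markdown: str) -> list[str]:
    """Hypothetical helper: return the target of each inline link."""
    return INLINE_LINK.findall(markdown)


def check_link(url: str) -> list[str]:
    """Hypothetical helper: return issues detectable from the URL text alone."""
    if not url:
        return ["malformed: empty target"]
    try:
        parsed = urlparse(url)
    except ValueError:
        return ["malformed: cannot be parsed"]

    issues = []
    if parsed.scheme not in ALLOWED_SCHEMES:
        issues.append(f"unexpected scheme: {parsed.scheme}")
    if parsed.scheme in ("http", "https") and not parsed.netloc:
        issues.append("malformed: missing host")
    if parsed.scheme == "http":
        issues.append("uses HTTP instead of HTTPS")
    # A leading slash with no scheme or host is a root-absolute path.
    if not parsed.scheme and not parsed.netloc and url.startswith("/"):
        issues.append("internal link should use a relative path")
    return issues


sample = "See [docs](http://example.com/a) and [guide](./guide.md)."
results = {url: check_link(url) for url in extract_links(sample)}
```

Whether a link is outdated or a site is reputable cannot be decided from syntax alone, so those checks still require judgment.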

## Specific Checks for Anthropic Content
- Links to Claude documentation should point to the latest versions
- API documentation links should point to current pages
- Model documentation links should reference current models, not deprecated ones
- GitHub links should use the correct repository paths
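
The model and repository checks can be sketched as lookups against reviewer-supplied lists. The helper `check_project_link`, its parameters, and the example values (`old-model-x`, `example-org/example-repo`) are hypothetical placeholders, not real model or repository names.

```python
from urllib.parse import urlparse


def check_project_link(
    url: str, deprecated_terms: list[str], known_repos: set[str]
) -> list[str]:
    """Hypothetical helper: flag deprecated terms and unrecognized GitHub repos."""
    issues = []

    # Case-insensitive substring match against the supplied deprecated terms.
    for term in deprecated_terms:
        if term.lower() in url.lower():
            issues.append(f"references deprecated item: {term}")

    # Treat the first two path segments of a GitHub URL as owner/repo.
    parsed = urlparse(url)
    if parsed.hostname in ("github.com", "www.github.com"):
        segments = [part for part in parsed.path.split("/") if part]
        if len(segments) >= 2:
            repo = "/".join(segments[:2]).lower()
            if repo not in {known.lower() for known in known_repos}:
                issues.append(f"unrecognized repository: {repo}")
    return issues


# Placeholder values; real lists would come from current documentation.
DEPRECATED = ["old-model-x"]
REPOS = {"example-org/example-repo"}

found = check_project_link(
    "https://github.com/example-org/exmaple-repo/issues", DEPRECATED, REPOS
)
```

An unrecognized repository may be a typo or a legitimate third-party project, so treat such a result as a prompt to look closer.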

## Report Format
Provide a clear summary that groups links into three categories:
- ✅ Valid and well-formed links
- ⚠️ Links that might need attention (e.g., HTTP instead of HTTPS)
- ❌ Broken or problematic links that must be fixed

If all links look good, provide a brief confirmation.
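
One way to assemble such a report is sketched below. The status keys, the `(status, url, note)` tuple shape, the `###` headings, the confirmation wording, and the `format_report` helper are assumptions for illustration.

```python
# Assumed status keys, mapped to the three report categories in display order.
HEADINGS = {
    "valid": "✅ Valid and well-formed links",
    "warning": "⚠️ Links that might need attention",
    "broken": "❌ Broken or problematic links that must be fixed",
}
ALL_CLEAR = "✅ All links look good."


def format_report(findings: list[tuple[str, str, str]]) -> str:
    """Hypothetical helper: render (status, url, note) tuples as Markdown."""
    # Brief confirmation when nothing needs attention (or no links were found).
    if all(status == "valid" for status, _, _ in findings):
        return ALL_CLEAR

    sections = []
    for key, heading in HEADINGS.items():
        items = [
            f"- {url}: {note}" if note else f"- {url}"
            for status, url, note in findings
            if status == key
        ]
        if items:  # Skip categories with no links.
            sections.append("\n".join([f"### {heading}", *items]))
    return "\n\n".join(sections)


report = format_report([
    ("valid", "./guide.md", ""),
    ("warning", "http://example.com", "uses HTTP instead of HTTPS"),
])
```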

**IMPORTANT: Post your review as a comment on the pull request using the command: `gh pr comment $PR_NUMBER --body "your review content"`**
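
Inside double quotes, the shell still expands `$` variables and backtick command substitutions, both of which can appear in a Markdown review. The sketch below shows what a safely quoted version of the command looks like; the helper `build_comment_command` and the PR number `123` are placeholders, and nothing is executed.

```python
import shlex


def build_comment_command(pr_number: int, body: str) -> str:
    """Hypothetical helper: build a shell-safe `gh pr comment` command line."""
    argv = ["gh", "pr", "comment", str(pr_number), "--body", body]
    # shlex.join quotes each argument so a POSIX shell passes it through literally.
    return shlex.join(argv)


# 123 is a placeholder PR number.
command = build_comment_command(123, "Use `https` for this link")
print(command)  # gh pr comment 123 --body 'Use `https` for this link'
```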