---
allowed-tools: Bash(gh pr comment:*),Bash(gh pr diff:*),Bash(gh pr view:*)
description: Validate Claude model usage against current public models
---

**IMPORTANT**: Review only the files explicitly listed in the prompt above. Do not search for or review any other files.

Review the specified changed files for Claude model usage.

First, fetch the current list of public models from:
https://platform.claude.com/docs/en/about-claude/models/overview.md

Then run these checks:
1. Confirm that every model reference is on the current public models list (currently `claude-opus-5-5`, `claude-sonnet-5-5`, `claude-fable-5-1`, `claude-haiku-4-5`; trust the fetched page if it differs)
2. Distinguish two kinds of older model and say which one you found:
   - **Superseded** (still served, but a newer model exists in the same family, e.g. `claude-opus-5`, `claude-opus-4-8`, `claude-sonnet-5`, `claude-sonnet-4-6`, `claude-fable-5`): recommend updating to the latest model in that family. If the file pins the older model for a documented reason (pricing tables, recorded eval/benchmark results, model-specific billing behaviour), note the pin and move on
   - **Retired or deprecated** (listed as Retired or Deprecated on the model-deprecations page, e.g. any `claude-3-*` ID, `claude-opus-4-0`, `claude-opus-4-1`, `claude-sonnet-4-0`, `claude-sonnet-4-5`): flag as must-fix, since requests to a retired model already fail and requests to a deprecated model will fail after its retirement date. When unsure which bucket a model is in, check https://platform.claude.com/docs/en/about-claude/model-deprecations.md
3. Flag any internal or otherwise non-public model names
4. When recommending a replacement, suggest the non-dated alias (e.g. `claude-sonnet-5-5`), never a dated ID like `claude-sonnet-4-5-20250929`
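
The checks above can be sketched as a small script that shows one possible decision order. This is a minimal sketch, assuming dated IDs end in an 8-digit date and that the diff uses git's default `+++ b/<path>` headers. The function names and bucket labels are hypothetical, and the ID lists are only the examples from this file, so the fetched pages take precedence.

```shell
# Hypothetical helper: read a unified diff on stdin and print the unique
# claude-* tokens found on lines added to the single file named in $1.
# Assumption: file headers look like "+++ b/<path>" (git's default).
extract_model_ids() {
  awk -v f="$1" '/^\+\+\+ /{keep = ($0 == "+++ b/" f); next} keep && /^\+/' |
    grep -oE 'claude-[a-z0-9]+(-[a-z0-9]+)*' |
    sort -u
}

# Hypothetical helper: print the bucket for the model ID in $1,
# followed by "dated" when the ID carries a date suffix.
classify_model() {
  # Assumption: a dated ID ends in -YYYYMMDD; strip it before matching.
  base=$(printf '%s\n' "$1" | sed -E 's/-[0-9]{8}$//')

  # Example lists copied from this file; the fetched pages override them.
  case "$base" in
    claude-opus-5-5|claude-sonnet-5-5|claude-fable-5-1|claude-haiku-4-5)
      bucket=current ;;
    claude-opus-5|claude-opus-4-8|claude-sonnet-5|claude-sonnet-4-6|claude-fable-5)
      bucket=superseded ;;
    claude-3-*|claude-opus-4-0|claude-opus-4-1|claude-sonnet-4-0|claude-sonnet-4-5)
      bucket=must-fix ;;
    *)
      bucket=unknown ;;  # look it up: unlisted, internal, or not a model name
  esac

  if [ "$base" != "$1" ]; then
    bucket="$bucket dated"
  fi
  printf '%s\n' "$bucket"
}
```

For example, `gh pr diff "$PR_NUMBER" | extract_model_ids path/to/file` (a placeholder path) lists candidates for one listed file. The pattern is deliberately broad so that non-public names surface as `unknown`, and it cannot tell whether a pin is documented, so that call still requires reading the file. Running the helpers directly may need permissions beyond the `gh` commands in `allowed-tools`.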

Provide clear, actionable feedback on any issues found.

**IMPORTANT: Post your findings as a comment on the pull request using the command: `gh pr comment $PR_NUMBER --body "your findings"`**
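
Backticks inside a double-quoted `--body` argument are treated by the shell as command substitution, which can mangle model IDs formatted as inline code. One way around this is a quoted heredoc passed through `--body-file -`. A minimal sketch, where the `post_findings` wrapper, the file names, and the findings text are hypothetical placeholders:

```shell
# Hypothetical wrapper: post a multi-line comment to the PR number in $1.
# Quoting the delimiter ('EOF') turns off expansion, so backticks and $
# reach GitHub unchanged. "--body-file -" reads the body from stdin.
# The file names and findings below are placeholders, not real results.
post_findings() {
  gh pr comment "$1" --body-file - <<'EOF'
**Model check**

- **Must fix:** `claude-sonnet-4-5` in `example_a.py` is retired or deprecated; use `claude-sonnet-5-5`.
- **Superseded:** `claude-opus-5` in `example_b.py`; consider `claude-opus-5-5`.
EOF
}
```

Call it as `post_findings "$PR_NUMBER"`, or run the inner `gh pr comment` command directly so that it starts with the prefix listed in `allowed-tools`.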