---
allowed-tools: Bash(gh pr comment:*),Bash(gh pr diff:*),Bash(gh pr view:*),Bash(echo:*),Read,Glob,Grep,WebFetch
description: Comprehensive review of Jupyter notebooks and Python scripts
---

**IMPORTANT**: Review only the files explicitly listed in the prompt above. Do not search for or review additional files.

Review the specified Jupyter notebooks and Python scripts using the Notebook review skill.

Provide a clear summary that groups your findings into these categories:
- ✅ What looks good
- ⚠️ Suggestions for improvement
- ❌ Critical issues that must be fixed

**IMPORTANT**: Post your review as a comment on the pull request by running `gh pr comment "$PR_NUMBER" --body "your review"`, replacing `your review` with the full text of your summary.
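
Inside a double-quoted `--body` string, the shell expands backticks and `$`, which code reviews often contain. A minimal sketch of one way around this swaps `--body` for `--body-file -` and feeds the review through a quoted heredoc. The `post_review` helper, the heading layout, and the findings are hypothetical placeholders, and `gh` is assumed to be installed and authenticated.

```shell
# Hypothetical helper: posts a review comment on the PR number passed as $1.
# Assumes gh is installed and authenticated.
post_review() {
  # "--body-file -" makes gh read the comment body from standard input.
  # Quoting the delimiter ('EOF') keeps backticks and $ literal.
  # The headings and findings are placeholders for the real review text.
  gh pr comment "$1" --body-file - <<'EOF'
### ✅ What looks good
- Placeholder finding that mentions `inline_code`

### ⚠️ Suggestions for improvement
- Placeholder finding that mentions $SOME_VARIABLE

### ❌ Critical issues that must be fixed
- Placeholder finding
EOF
}
```

The helper would be called as `post_review "$PR_NUMBER"`. Because `allowed-tools` lists `gh pr comment` and not the helper, running the inner `gh pr comment` command directly is likely the safer choice here.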
