---
allowed-tools: Bash(gh issue view:*), Bash(gh issue list:*), Bash(gh issue comment:*), Bash(gh issue edit:*), Bash(gh issue close:*), Read, Glob, Grep, AskUserQuestion
description: Review and respond to a GitHub issue
---

## Arguments

- `$ARGUMENTS`: The issue number to review
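
The argument is substituted into shell commands, and an unquoted `#123` would start a shell comment and drop the rest of the line. A minimal sketch of a check, assuming a hypothetical helper named `normalize_issue_number` and assuming only plain numbers (with an optional leading `#`) should be accepted:

```bash
# Hypothetical helper: print a bare issue number, or fail on anything else.
normalize_issue_number() {
  # Drop one leading "#" so that "#123" and "123" are treated alike.
  number="${1#"#"}"
  case "$number" in
    # Reject empty input and anything containing a non-digit.
    ''|*[!0-9]*) echo "not an issue number: $1" >&2; return 1 ;;
    *) printf '%s\n' "$number" ;;
  esac
}
```

If the check fails, ask the user for the issue number rather than guessing.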

## Your task

Review the specified GitHub issue and help draft an appropriate response based on our community guidelines.

### Step 1: Gather issue context

Fetch the issue details, including comments:
```bash
# Fetch the issue metadata, body, and comment thread as JSON
gh issue view "$ARGUMENTS" --repo anthropics/claude-cookbooks --json number,title,body,author,labels,state,comments,createdAt
```
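
For long threads, the raw JSON can be flattened into readable text with the `--jq` flag. A minimal sketch, assuming a hypothetical helper named `show_thread` and assuming the issue and each comment expose the author as `.author.login`:

```bash
# Hypothetical helper: print the title, body, and comments of issue $1 as plain text.
show_thread() {
  # Assumption: authors are available as .author.login in the JSON output.
  gh issue view "$1" --repo anthropics/claude-cookbooks \
    --json title,author,body,comments \
    --jq '"\(.author.login): \(.title)", .body, (.comments[] | "\(.author.login): \(.body)")'
}
```

Prefixing each comment with its author makes it easier to see whether someone has already answered.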

### Step 2: Classify the issue

Determine the issue type based on its content:

1. **Spam/Noise**: Gibberish, test posts, off-topic content, or malicious intent
2. **Bug Report**: Reports broken code, links, or incorrect information in cookbooks
3. **Cookbook Proposal**: Proposes new content or significant additions
4. **Question**: Asks about usage, API behavior, or seeks clarification
5. **Community Resource**: Shares an external project or resource (redirect to Discord)
6. **Duplicate**: Repeats an issue that has already been reported or addressed

### Step 3: Check for related context

If the issue references specific files or notebooks:
- Read the referenced files to understand the context
- Check whether the issue is valid (e.g., confirm the reported broken link appears in the file)
- Look for related issues or PRs that may already address it
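
These checks can be sketched as two small helpers. The names `extract_paths` and `find_related`, the file extensions, and the limit of 10 results are assumptions for illustration:

```bash
# Hypothetical helper: read issue text on stdin and list unique path-like strings.
extract_paths() {
  # Assumption: only .ipynb, .py, and .md references are of interest.
  grep -oE '[A-Za-z0-9_./-]+\.(ipynb|py|md)' | sort -u
}

# Hypothetical helper: search open and closed issues for the terms in $1.
find_related() {
  gh issue list --repo anthropics/claude-cookbooks --state all \
    --search "$1" --limit 10 --json number,title,state
}
```

Treat extracted paths as candidates and confirm them with Glob or Read. `gh issue list` returns issues only; searching PRs needs `gh pr list`, which, like shell `grep` and `sort`, is not in `allowed-tools` and may prompt for permission.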

### Step 4: Draft a response

Based on the issue type, draft an appropriate response following these guidelines:

#### For Spam/Noise:
- Recommend closing without comment
- Flag any security concerns

#### For Bug Reports:
- Acknowledge the report and thank the reporter
- Verify the issue if possible (check the referenced file/code)
- If valid and simple: invite them to submit a PR with signed commits
- If valid and complex: acknowledge it and let them know it's on our radar
- If already fixed: reference the fix (PR/commit)
- Example: "Thanks for the report! Would you be open to submitting a PR to fix this? If so, please ensure you use [signed commits](https://docs.github.com/en/authentication/managing-commit-signature-verification/signing-commits)."

#### For Cookbook Proposals:
- Thank them for the proposal
- Evaluate against our criteria:
  - Does it focus on Claude API/SDK capabilities directly?
  - Is it practical with clear educational value?
  - Is it differentiated from existing content?
- If promising: express interest and ask clarifying questions if needed
- If not a fit: politely explain why and redirect to appropriate resources
- Example redirect: "While [topic] is interesting, we focus on showcasing Claude's native API capabilities. We'd encourage you to think about what specific Claude features you want to demonstrate rather than translating patterns from external frameworks."

#### For Questions:
- Provide helpful, direct answers when possible
- Link to relevant documentation: https://docs.claude.com
- Reference specific cookbook examples if applicable
- Suggest Discord for ongoing discussion: https://anthropic.com/discord
- If it's an API bug: direct them to report it through the appropriate channel

#### For Community Resources:
- Thank them for sharing but redirect to better venues
- This repo is for cookbook issues, not community showcases
- Close the issue after redirecting
- Example: "Thanks for sharing your project! We don't track community resources as GitHub issues, but there are great places to share your work: the **#share-your-project** channel on our [Discord](https://anthropic.com/discord) or the [r/ClaudeAI](https://reddit.com/r/ClaudeAI) community on Reddit."

#### For Duplicates:
- Reference the original issue/PR
- Close as duplicate if appropriate
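
Once the user approves (Step 7), handling a duplicate can be sketched as a label followed by a close that links the original. The helper name `close_as_duplicate` and the comment wording are placeholders:

```bash
# Hypothetical helper: label issue $1 as a duplicate of issue $2, then close it.
close_as_duplicate() {
  # The close runs only if labeling succeeds.
  gh issue edit "$1" --repo anthropics/claude-cookbooks --add-label "duplicate" &&
    gh issue close "$1" --repo anthropics/claude-cookbooks \
      --comment "Closing as a duplicate of #$2."
}
```

Writing the original as `#<number>` lets GitHub link the two issues.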

### Step 5: Suggest labels

Recommend appropriate labels based on issue type:
- `bug` - Bug reports
- `enhancement` - Feature requests or proposals
- `question` - Questions
- `documentation` - Docs improvements
- `duplicate` - Already reported in another issue or PR
- `wontfix` - Won't be addressed
- `good first issue` - Simple fixes for new contributors
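
One possible default mapping from the Step 2 classification to these labels is sketched here. The helper name `suggest_label`, the short type keys, and leaving spam and community resources unlabeled are assumptions:

```bash
# Hypothetical helper: print the default label for an issue type, if any.
suggest_label() {
  case "$1" in
    bug)       echo "bug" ;;
    proposal)  echo "enhancement" ;;
    question)  echo "question" ;;
    duplicate) echo "duplicate" ;;
    # Assumption: spam and community resources are closed without a label.
    spam|community) ;;
    *) echo "unknown issue type: $1" >&2; return 1 ;;
  esac
}
```

`documentation`, `wontfix`, and `good first issue` depend on the specifics of the issue rather than its type, so they remain judgment calls on top of the default.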

### Step 6: Present the review

Present your findings to the user:

1. **Issue Summary**: Brief description of the issue
2. **Classification**: The issue type from Step 2
3. **Validity Check**: Whether the issue is valid and actionable (if checked)
4. **Suggested Response**: Draft comment to post
5. **Suggested Labels**: Labels to add
6. **Suggested Action**: Whether to comment, close, or take other action

### Step 7: Get user approval

Use AskUserQuestion to ask:
- Whether to post the drafted response
- Whether to add the suggested labels
- Whether to close the issue (if appropriate)

### Step 8: Take action (if approved)

Run only the actions the user approved:

**To post a comment:**
```bash
# Replace YOUR_RESPONSE with the approved draft
gh issue comment "$ARGUMENTS" --repo anthropics/claude-cookbooks --body "YOUR_RESPONSE"
```
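
Inside double quotes, the shell still interprets backticks and `$`, so a response containing inline code can be mangled or executed as a command. A safer sketch passes the body on stdin through a quoted heredoc; the helper name `post_comment` is an assumption, and the body is placeholder text taken from the example question response:

```bash
# Hypothetical helper: post a multi-line comment on issue $1.
post_comment() {
  # "--body-file -" reads the body from stdin; quoting 'EOF' disables expansion.
  gh issue comment "$1" --repo anthropics/claude-cookbooks --body-file - <<'EOF'
Hi @username!

The `cache_control` parameter is needed because... [explanation]
EOF
}
```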

**To add labels:**
```bash
# Pass the approved labels as one comma-separated list
gh issue edit "$ARGUMENTS" --repo anthropics/claude-cookbooks --add-label "label1,label2"
```
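
Labels such as `good first issue` contain spaces, so the list has to reach `gh` as a single quoted argument. A minimal sketch, assuming a hypothetical helper named `add_labels`:

```bash
# Hypothetical helper: add_labels ISSUE LABEL [LABEL...]
add_labels() {
  issue="$1"
  shift
  # Join the remaining arguments with commas; the subshell keeps IFS unchanged outside.
  labels="$(IFS=,; printf '%s' "$*")"
  gh issue edit "$issue" --repo anthropics/claude-cookbooks --add-label "$labels"
}
```

For example, `add_labels 9 bug "good first issue"` passes `bug,good first issue` to `--add-label`.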

**To close an issue:**
```bash
gh issue close $ARGUMENTS --repo anthropics/claude-cookbooks --reason "not planned"
```
Or with a comment:
```bash
gh issue close $ARGUMENTS --repo anthropics/claude-cookbooks --comment "Closing because..."
```
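
`--reason` also accepts `completed`, which fits a bug that was already fixed better than `not planned`. A sketch that picks the reason and makes the comment optional, assuming a hypothetical helper named `close_issue` and a hypothetical outcome key `fixed`:

```bash
# Hypothetical helper: close_issue ISSUE OUTCOME [COMMENT]
close_issue() {
  # Assumption: only already-fixed issues are closed as "completed".
  case "$2" in
    fixed) reason="completed" ;;
    *)     reason="not planned" ;;
  esac
  if [ -n "${3:-}" ]; then
    gh issue close "$1" --repo anthropics/claude-cookbooks --reason "$reason" --comment "$3"
  else
    # No comment given, as recommended for spam.
    gh issue close "$1" --repo anthropics/claude-cookbooks --reason "$reason"
  fi
}
```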

## Response Tone Guidelines

- Be professional, friendly, and concise
- Thank contributors for their engagement
- Be direct but not dismissive when declining proposals
- Provide actionable next steps when possible
- Link to resources rather than explaining everything inline
- Don't over-explain or be overly apologetic

## Example Responses

**Bug Report Response:**
```
Hi @username, thanks for the detailed report!

I can confirm the link is broken. Would you be open to submitting a PR to fix this? If so, please ensure you use [signed commits](https://docs.github.com/en/authentication/managing-commit-signature-verification/signing-commits).

If you'd prefer not to submit a PR, no worries! We'll get this fixed.
```

**Question Response:**
```
Hi @username!

The `cache_control` parameter is needed because... [explanation]

For more details, check out the [prompt caching documentation](https://docs.claude.com/en/docs/build-with-claude/prompt-caching).

If you have follow-up questions, our [Discord](https://anthropic.com/discord) is a great place for discussion!
```

**Proposal Decline Response:**
```
Hi @username, thanks for the detailed proposal!

While the concept is interesting, we focus our cookbooks on demonstrating Claude's native API capabilities directly. We'd encourage you to consider:

- What specific Claude API features are you showcasing?
- How is this differentiated from existing documentation?
- Can users run this self-contained without external dependencies?

If you can reframe the proposal around these questions, we'd be happy to reconsider. Thanks for your engagement with the SDK!
```
