---
allowed-tools: Bash(gh pr diff:*), Bash(gh pr view:*), Bash(gh pr review:*), Bash(git diff:*), Bash(git log:*), Task, Read, Glob, Grep
description: Review a pull request and post the review to GitHub (CI/automated use)
---

## Arguments

- `$ARGUMENTS`: The PR number to review
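
An empty argument is worth catching early, because `gh pr view` without an argument falls back to the pull request for the current branch. A minimal sketch of that check, assuming only a bare number is accepted (`is_pr_number` is a hypothetical helper, not part of `gh`):

```bash
# Hypothetical helper: succeeds only when the argument is a non-empty string of digits.
# Assumption: URLs and branch names are rejected even though gh itself accepts them.
is_pr_number() {
  case "${1}" in
    '' | *[!0-9]*) return 1 ;; # empty, or contains a non-digit character
    *) return 0 ;;
  esac
}
```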

## Your task

Review the specified pull request and post a review to GitHub. This command is designed for CI/automated environments.

### Step 1: Gather PR context

Get the PR details and diff:
```bash
gh pr view $ARGUMENTS
gh pr diff $ARGUMENTS
```
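
The review step also needs the list of changed files, which `gh pr diff --name-only` prints. One possible way to collect all three pieces, sketched under the assumption that `gh` is installed and authenticated (`gather_pr_context` and the section labels are hypothetical):

```bash
# Hypothetical helper: prints PR details, changed file paths, and the full diff.
# Assumption: gh is already authenticated in the CI environment.
gather_pr_context() {
  pr="${1}"
  printf '## Details\n'
  gh pr view "$pr" || return 1 # stop early if the PR cannot be loaded
  printf '\n## Changed files\n'
  gh pr diff "$pr" --name-only || return 1
  printf '\n## Diff\n'
  gh pr diff "$pr"
}
```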

### Step 2: Review the code changes

Use the Task tool with `subagent_type: "code-reviewer"` to review the changes thoroughly. Pass the agent the diff and the list of changed files.

The code-reviewer agent will analyze:
- Code quality and best practices
- Potential bugs or issues
- Security concerns
- Performance considerations
- Documentation and comments
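
The hand-off to the agent could be assembled roughly as follows. This is a sketch only: `build_review_prompt`, the prompt wording, and the `critical`/`minor` labels are assumptions, not a format the code-reviewer agent requires.

```bash
# Hypothetical helper: builds the text handed to the code-reviewer agent.
# First argument: newline-separated changed files. Standard input: the diff.
build_review_prompt() {
  # Assumption: the wording and severity labels below are illustrative only.
  cat <<'EOF'
Review this pull request for code quality and best practices, potential bugs,
security concerns, performance, and documentation and comments.
Label each finding "critical" or "minor" and cite it as file:line.
EOF
  printf '\nChanged files:\n%s\n\nDiff:\n' "${1}"
  cat # copy the diff from standard input unchanged
}
```

For a hypothetical PR 123: `gh pr diff 123 | build_review_prompt "$(gh pr diff 123 --name-only)"`. Asking for a severity label on each finding makes the review outcome easier to determine.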

### Step 3: Determine review outcome

Based on the code review findings, choose exactly one review action:
- **APPROVE** (`--approve`): No significant issues found
- **REQUEST_CHANGES** (`--request-changes`): At least one critical issue must be fixed before merging
- **COMMENT** (`--comment`): Only suggestions or minor issues that don't block merging
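
These rules can be sketched as a small decision function, assuming the findings have already been counted by severity (`review_flag` and its two count arguments are hypothetical):

```bash
# Hypothetical helper: maps finding counts to a gh pr review flag.
# First argument: number of critical findings. Second: number of minor findings.
review_flag() {
  if [ "${1}" -gt 0 ]; then
    printf '%s\n' '--request-changes' # any critical issue blocks the merge
  elif [ "${2}" -gt 0 ]; then
    printf '%s\n' '--comment' # assumption: any minor finding yields a comment
  else
    printf '%s\n' '--approve'
  fi
}
```

Critical findings are checked first so that a PR with both critical and minor issues still gets `--request-changes`.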

### Step 4: Post the review

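Post the review to GitHub, passing the flag for the action chosen in Step 3:
```bash
# Replace REVIEW_FLAG with exactly one of: --approve, --request-changes, --comment
gh pr review $ARGUMENTS --body "YOUR_REVIEW_BODY" REVIEW_FLAG
```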
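
Review bodies often contain backticks and `$`, which the shell expands inside double quotes. A minimal sketch of an alternative that swaps `--body` for `--body-file -` so the body is read from standard input (`post_review` is a hypothetical wrapper):

```bash
# Hypothetical wrapper: first argument is the PR number, second is the review flag.
# The review body is read from standard input, so it needs no shell escaping.
post_review() {
  case "${2}" in
    --approve | --request-changes | --comment) ;; # valid flag, continue
    *)
      printf 'unknown review flag: %s\n' "${2}" >&2
      return 2
      ;;
  esac
  gh pr review "${1}" "${2}" --body-file -
}
```

Feeding the body through a quoted heredoc (`<<'EOF'`) keeps the Markdown literal.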

Format your review body using this template with collapsible sections:

```markdown
## PR Review

**Recommendation**: APPROVE | REQUEST_CHANGES | COMMENT

### Summary
[1-2 sentence overview of what this PR does]

<details>
<summary>Actionable Feedback (N items)</summary>

List specific items that need attention. Use checkboxes for trackable items:

- [ ] `file.py:42` - Description of issue or required change
- [ ] `notebook.ipynb` (in cell with `some_code = ...`) - Description
- [ ] General: Description of non-file-specific feedback

</details>

<details>
<summary>Detailed Review</summary>

### Code Quality
[Analysis of code patterns, readability, maintainability]

### Security
[Any security considerations or concerns]

### Suggestions
[Optional improvements that aren't blocking]

### Positive Notes
[What was done well - be specific]

</details>
```

**Guidelines:**
- Keep the summary and actionable feedback visible (outside collapsed sections)
- Put detailed analysis in the collapsed "Detailed Review" section to reduce noise
- Use checkboxes in actionable feedback so authors can track what they've addressed
- For Jupyter notebooks, reference code snippets instead of cell numbers (e.g., "in cell with `data = pd.read_csv(...)`")
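
The "Actionable Feedback" section of the template could be generated so that `N` always matches the number of checkboxes. A sketch, assuming one finding per input line (`render_feedback` is a hypothetical helper):

```bash
# Hypothetical helper: turns one finding per line on standard input into the
# "Actionable Feedback" block, with the item count filled in.
render_feedback() {
  count=0
  list=""
  # The second test keeps a final line that lacks a trailing newline.
  while IFS= read -r line || [ -n "$line" ]; do
    [ -n "$line" ] || continue # skip empty lines
    count=$((count + 1))
    list="${list}- [ ] ${line}
"
  done
  printf '<details>\n<summary>Actionable Feedback (%d items)</summary>\n\n' "$count"
  printf '%s\n</details>\n' "$list"
}
```

The blank line after `</summary>` matters: without it, GitHub treats the following lines as raw HTML and does not render the checkboxes.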

**Important:** The `gh pr review` command produces no output on success. Only run this command once - do not retry if there is no output, as that indicates success.
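
One way to follow this rule is to judge the result by exit status rather than by output. A minimal sketch, assuming the body has been saved to a file (`submit_review_once` and its messages are hypothetical):

```bash
# Hypothetical wrapper: calls gh exactly once and reports based on its exit status.
# Arguments: PR number, review flag, path to the review body file.
submit_review_once() {
  if gh pr review "${1}" "${2}" --body-file "${3}"; then
    printf 'Review posted to PR #%s\n' "${1}"
  else
    rc=$? # exit status of the failed gh call
    printf 'gh pr review failed with status %s; not retrying\n' "$rc" >&2
    return "$rc"
  fi
}
```

If the outcome is still unclear, `gh pr view $ARGUMENTS --json reviews` lists the existing reviews without posting anything.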
