---
allowed-tools: Bash(gh pr checkout:*), Bash(gh pr diff:*), Bash(gh pr view:*), Bash(gh pr review:*), Bash(git diff:*), Bash(git log:*), Task, Read, Glob, Grep, AskUserQuestion
description: Review an open pull request and optionally post the review to GitHub
---

## Arguments

- `$ARGUMENTS`: The PR number or URL to review

## Your task

Review the specified pull request and provide feedback.

### Step 1: Check out the PR

First, check out the PR branch locally:
```
gh pr checkout $ARGUMENTS
```
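
If the local branch is stale, the files you read may not match the diff under review. A minimal sketch of one way to confirm the checkout, assuming a `PR` variable that holds the PR number or URL (the variable and the `checkout_matches_pr` helper are hypothetical):

```shell
# Hypothetical helper: succeeds only when local HEAD is the PR's head commit.
# Assumption: PR holds the PR number or URL.
checkout_matches_pr() {
  # Commit SHA that GitHub reports as the head of the PR
  remote_head=$(gh pr view "$PR" --json headRefOid --jq '.headRefOid') || return 1
  # Commit SHA currently checked out
  local_head=$(git log -1 --format=%H) || return 1
  [ "$remote_head" = "$local_head" ]
}
```

Both underlying calls (`gh pr view` and `git log`) are read-only, so the check is safe to repeat.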

### Step 2: Gather PR context

Get the PR details and the full diff:
```
gh pr view $ARGUMENTS
gh pr diff $ARGUMENTS
```
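
The commit history can add context that the combined diff hides. A rough sketch that lists the PR's commits, assuming the base branch lives on an up-to-date remote named `origin` and that `PR` holds the PR number or URL (`PR` and `list_pr_commits` are hypothetical names):

```shell
# Hypothetical helper: prints one line per commit that is on HEAD but not on the base branch.
# Assumptions: PR holds the PR number or URL; the remote is "origin" and has been fetched.
list_pr_commits() {
  # Look up the branch this PR targets instead of assuming "main"
  base=$(gh pr view "$PR" --json baseRefName --jq '.baseRefName') || return 1
  git log --oneline "origin/${base}..HEAD"
}
```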

### Step 3: Review the code changes

Use the Task tool with `subagent_type: "code-reviewer"` to review the changes thoroughly. Pass the agent the diff and the list of changed files.

The code-reviewer agent will analyze:
- Code quality and best practices
- Potential bugs or issues
- Security concerns
- Performance considerations
- Documentation and comments
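
One possible way to assemble the agent's input is to combine the focus areas, the changed file names, and the diff into a single prompt. The wording of the prompt, the `PR` variable, and the `build_review_prompt` helper are assumptions, not a required format:

```shell
# Hypothetical helper: prints a prompt for the code-reviewer agent to stdout.
# Assumption: PR holds the PR number or URL; the prompt wording is illustrative.
build_review_prompt() {
  # --name-only limits the output to the paths of changed files
  files=$(gh pr diff "$PR" --name-only) || return 1
  patch=$(gh pr diff "$PR") || return 1
  printf '%s\n\n' 'Review this PR for code quality, bugs, security, performance, and documentation.'
  # Passing the text through %s keeps any % characters in the diff literal
  printf 'Changed files:\n%s\n\nDiff:\n%s\n' "$files" "$patch"
}
```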

### Step 4: Present the review

After the code review is complete, present the review to the user using this format:

```
## PR Review

**Recommendation**: APPROVE | REQUEST_CHANGES | COMMENT

### Summary
[1-2 sentence overview of what this PR does]

### Actionable Feedback (N items)
- [ ] `file.py:42` - Description of issue or required change
- [ ] `notebook.ipynb` (in cell with `some_code = ...`) - Description

### Detailed Review

#### Code Quality
[Analysis of code patterns, readability, maintainability]

#### Security
[Any security considerations]

#### Suggestions
[Optional improvements]

#### Positive Notes
[What was done well]
```

**Guidelines:**
- Use checkboxes for actionable items so authors can track progress
- For Jupyter notebooks, reference code snippets instead of cell numbers
- Give specific `file:line` references where possible
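
Line numbers for those references can be read from the diff's hunk headers, where `@@ -10,3 +12,5 @@` means the hunk starts at line 12 of the new file. A minimal sketch, assuming git's default `b/` path prefix (the `hunk_locations` helper is hypothetical):

```shell
# Hypothetical helper: reads a unified diff on stdin, prints file:line for each hunk.
# Assumption: the diff uses git's default "b/" prefix for new-file paths.
hunk_locations() {
  file=""
  while IFS= read -r line; do
    case "$line" in
      "+++ /dev/null") file="" ;;               # deleted file: nothing to reference
      "+++ b/"*) file=${line#"+++ b/"} ;;       # remember the current file path
      "@@ "*)
        [ -n "$file" ] || continue
        start=${line#*+}                        # drop text up to the first "+"
        start=${start%%[, ]*}                   # keep only the starting line number
        printf '%s:%s\n' "$file" "$start"
        ;;
    esac
  done
}
```

Feeding it a zero-context diff, for example `git diff -U0 origin/main...HEAD | hunk_locations` (base branch name assumed), makes each location point at the change itself rather than at a leading context line.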

### Step 5: Ask about posting the review

Use the AskUserQuestion tool to ask the user:
- Whether they want to post this review to GitHub
- What review action to take: APPROVE, REQUEST_CHANGES, or COMMENT

### Step 6: Post the review (if confirmed)

If the user confirms, post the review with exactly one action flag:
```
gh pr review $ARGUMENTS --body "YOUR_REVIEW_BODY" --comment  # or --approve, or --request-changes
```

When posting to GitHub, wrap the Actionable Feedback and Detailed Review sections in collapsible `<details>` tags to reduce noise:

```markdown
## PR Review

**Recommendation**: APPROVE | REQUEST_CHANGES | COMMENT

### Summary
[summary]

<details>
<summary>Actionable Feedback (N items)</summary>

- [ ] items...

</details>

<details>
<summary>Detailed Review</summary>

[full review content]

</details>
```
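
Review bodies usually contain backticks and dollar signs, which the shell expands inside a double-quoted `--body` string. One way around this is to send the body on stdin with `--body-file -` and a quoted heredoc. In this sketch the `PR` variable, the `post_review_comment` helper, and the body text are placeholders:

```shell
# Hypothetical helper: posts a COMMENT review whose body is read from stdin.
# Assumption: PR holds the PR number or URL; the body below is placeholder text.
post_review_comment() {
  # Quoting the delimiter ('EOF') disables all expansion inside the heredoc
  gh pr review "$PR" --comment --body-file - <<'EOF'
## PR Review

**Recommendation**: COMMENT

<details>
<summary>Actionable Feedback (1 item)</summary>

- [ ] `file.py:42` - Description of issue or required change

</details>
EOF
}
```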

Use the appropriate flag based on the user's choice:
- `--approve` for APPROVE
- `--request-changes` for REQUEST_CHANGES
- `--comment` for COMMENT only
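
This mapping can be sketched as a small lookup that rejects anything unexpected, assuming the user's choice is stored in an `ACTION` variable (`ACTION` and `review_flag` are hypothetical names):

```shell
# Hypothetical helper: prints the gh flag for the chosen review action.
# Assumption: ACTION holds APPROVE, REQUEST_CHANGES, or COMMENT.
review_flag() {
  case "$ACTION" in
    APPROVE)         printf '%s\n' '--approve' ;;
    REQUEST_CHANGES) printf '%s\n' '--request-changes' ;;
    COMMENT)         printf '%s\n' '--comment' ;;
    *)
      # Fail instead of guessing an action the user did not choose
      printf 'unknown action: %s\n' "$ACTION" >&2
      return 1
      ;;
  esac
}
```

Chaining it as `flag=$(review_flag) && gh pr review "$PR" --body "$BODY" "$flag"` (with `PR` and `BODY` also assumed) means nothing is posted when the action is not recognized.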

**Important:** The `gh pr review` command produces no output on success. Only run this command once - do not retry if there is no output, as that indicates success.
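
To confirm the result without posting again, rely on the exit status and a read-only query. A minimal sketch, assuming `PR`, `BODY`, and `FLAG` variables and that the last entry in the `reviews` array is the newest one (the `post_once` helper is hypothetical):

```shell
# Hypothetical helper: posts the review a single time, then prints the latest review state.
# Assumptions: PR, BODY, and FLAG are set; the last item in "reviews" is the newest.
post_once() {
  if gh pr review "$PR" --body "$BODY" "$FLAG"; then
    # Read-only check, safe to repeat
    gh pr view "$PR" --json reviews --jq '.reviews[-1].state'
  else
    # Report the failure and leave any retry decision to the user
    echo 'gh pr review failed; check the PR before trying again' >&2
    return 1
  fi
}
```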
